# Product Counsel Plugin

Product legal workflows: launch review, marketing claims review, feature risk assessment, and fast "is this a problem?" triage. All four are built around a risk calibration learned from your actual launch review history, so they reflect what blocks a launch at *your* company rather than a generic standard.

**Every output is a draft for attorney review (cited, flagged, and gated), not a legal conclusion.** The plugin does the work: it reads the documents, applies your playbook, finds the issues, and drafts the memo. A lawyer reviews, verifies, and decides. Citations are tagged by source so you know which ones came from a research tool and which ones need checking. Privilege markers are applied conservatively so that privilege is not waived by accident. Consequential actions (filing, sending, executing) are gated behind explicit confirmation.

## Who this is for

| Role | Primary workflows |
|---|---|
| **Product counsel** | Launch review, feature risk assessment, calibration maintenance |
| **Product managers** | Self-serve "is this a problem?" triage |
| **Marketing** | Claims review before copy ships |
| **GC / Legal leadership** | Feature risk assessments for escalated items |

## First run: the cold-start interview

The interview connects to your launch tracker (Jira/Linear), reads ten of your past launch reviews, and learns what you actually block vs. what you wave through. It then builds a risk calibration table that every other skill reads from.

Your configuration is stored at `~/.claude/plugins/config/claude-for-legal/product-legal/CLAUDE.md` and survives plugin updates.

```
/product-legal:cold-start-interview
```

## Commands

| Command | What it does |
|---|---|
| `/product-legal:cold-start-interview` | First-run setup: interviews you and builds the risk calibration table |
| `/product-legal:launch-review [PRD or ticket]` | Full launch review against your framework |
| `/product-legal:marketing-claims-review [copy]` | Marketing claims review |
| `/product-legal:is-this-a-problem [question]` | Fast "is this a problem?" answer |
| `/product-legal:matter-workspace` | Manage matter workspaces (multi-client private practice only): `new`, `list`, `switch`, `close`, `none` |

## Skills

| Skill | Purpose |
|---|---|
| **cold-start-interview** | Writes `~/.claude/plugins/config/claude-for-legal/product-legal/CLAUDE.md` from the interview and your past launch reviews |
| **launch-review** | Category-by-category review, calibrated to your company |
| **marketing-claims-review** | Sorts claims into a taxonomy: puffery/factual/comparative/implied/absolute |
| **feature-risk-assessment** | Deep dive on one issue when a launch review isn't enough |
| **is-this-a-problem** | Same-minute triage for the quick Slack question |
| **matter-workspace** | Create, list, switch, and close matter workspaces for multi-client practices; isolates each client/matter so context does not leak across them |

## Interactive commands vs. scheduled agents

The commands above run when you invoke them, while you're working a matter. The agent below runs on a schedule and catches what moves while you're not looking:

| Agent | What it watches | Default cadence |
|---|---|---|
| **launch-watcher** | Launch tracker (Jira/Linear), for upcoming launches that likely need legal review; filters tickets with launch dates in the next 30 days against the calibration table | Daily |
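
The filter in that row can be sketched as two checks: a 30-day window and a calibration lookup. This is a rough illustration, not the agent's code. The `Ticket` fields, the ticket keys, and the outcome labels are hypothetical.

```python
from dataclasses import dataclass
from datetime import date, timedelta


@dataclass
class Ticket:
    """Hypothetical subset of the fields on a tracker ticket."""
    key: str
    launch_date: date
    category: str


def needs_review(tickets, calibration, today, window_days=30):
    """Hypothetical helper: keys of tickets launching soon in a blocking category."""
    horizon = today + timedelta(days=window_days)
    return [
        t.key
        for t in tickets
        if today <= t.launch_date <= horizon
        and calibration[t.category] == "block"
    ]


# Hypothetical calibration table and tickets.
calibration = {"data collection": "block", "pricing test": "wave_through"}
tickets = [
    Ticket("PROJ-1", date(2025, 1, 20), "data collection"),  # in window, blocks
    Ticket("PROJ-2", date(2025, 1, 20), "pricing test"),     # in window, waved through
    Ticket("PROJ-3", date(2025, 3, 1), "data collection"),   # outside the window
]

flagged = needs_review(tickets, calibration, today=date(2025, 1, 1))
print(flagged)  # ['PROJ-1']
```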

## Integrations

**Connect a research tool first: the citation guardrails depend on it.** Without one, every citation is tagged `[verify]` and the reviewer note above each deliverable records that sources weren't verified. Skills work either way; a research tool (CourtListener) just shifts verification work off your plate.
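
A minimal sketch of that tagging rule, assuming the research tool can be modeled as a yes/no lookup. Only the `[verify]` tag comes from the behavior described above; the `tag_citations` helper, the `[research tool]` label, the note wording, and the placeholder citations are hypothetical.

```python
def tag_citations(citations, lookup=None):
    """Hypothetical helper: return (tagged citations, reviewer note).

    `lookup` stands in for a research tool and returns True when it finds a citation.
    """
    if lookup is None:
        # No research tool connected: every citation needs manual checking.
        return [f"{c} [verify]" for c in citations], "Sources were not verified."

    # Tag by source: came from the research tool, or needs checking.
    tagged = [
        f"{c} [research tool]" if lookup(c) else f"{c} [verify]"
        for c in citations
    ]
    return tagged, "Check the citations tagged [verify]."


cites = ["Citation A", "Citation B"]  # placeholders, not real authorities

without_tool, note = tag_citations(cites)
with_tool, _ = tag_citations(cites, lookup=lambda c: c == "Citation A")

print(without_tool)  # ['Citation A [verify]', 'Citation B [verify]']
print(with_tool)     # ['Citation A [research tool]', 'Citation B [verify]']
```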

The plugin ships with these connectors configured in `.mcp.json`:

- **Slack** — search messages, read channels, find discussions (general bucket)
- **Google Drive** — search, read, and fetch documents (general bucket)
- **Linear** — issue tracking and project management
- **Atlassian** — Jira issues and Confluence pages
- **Asana** — tasks and project tracking

With a tracker connected, cold-start-interview pulls launch history, launch-review pulls ticket context, and the launch-watcher agent monitors the launch calendar.
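
If you want to see which trackers your `.mcp.json` declares, a short script may be enough. Servers are listed under a top-level `mcpServers` key. This sketch compares the server names with the tracker names above, ignoring case; check the names against your file. The sample content and the `configured_trackers` helper are hypothetical.

```python
import json

# Tracker names from the list above, compared without regard to case.
TRACKERS = {"linear", "atlassian", "asana"}


def configured_trackers(mcp_json_text):
    """Hypothetical helper: tracker names declared in .mcp.json, sorted."""
    config = json.loads(mcp_json_text)
    # Servers live under a top-level "mcpServers" object.
    servers = config.get("mcpServers", {})
    return sorted(TRACKERS & {name.lower() for name in servers})


# Hypothetical file content; per-server settings are left empty.
SAMPLE = '{"mcpServers": {"slack": {}, "linear": {}, "asana": {}}}'

found = configured_trackers(SAMPLE)
print(found)  # ['asana', 'linear']
```

An entry in the file only shows that a connector is configured, not that it is reachable from your environment.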

## Quick start

```
/product-legal:cold-start-interview
```

Then:

```
/product-legal:is-this-a-problem "Can we A/B test the pricing page?"
```

→ Same-minute answer calibrated to your risk table.

```
/product-legal:launch-review PROJ-1234
```

→ Full review, category-by-category, with action items.

## How it learns

Your practice profile at `~/.claude/plugins/config/claude-for-legal/product-legal/CLAUDE.md` isn't static — it improves as you use the plugin. Skills tell you when an output used a default you should tune. You can re-run setup, edit the file directly, or tell a skill to record a new position.
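
If you edit the file directly, it may help to keep a backup first. The sketch below copies the profile. The `backup_profile` helper and the `.bak` suffix are hypothetical; when you edit, match whatever structure setup actually wrote. The demo runs against a temporary file, not your real profile.

```python
import shutil
import tempfile
from pathlib import Path


def backup_profile(profile):
    """Hypothetical helper: back up the profile and return the backup path."""
    backup = profile.with_name(profile.name + ".bak")
    shutil.copy2(profile, backup)
    return backup


# Demo on a throwaway copy with hypothetical content.
with tempfile.TemporaryDirectory() as tmp:
    demo = Path(tmp) / "CLAUDE.md"
    demo.write_text("# Practice profile\n", encoding="utf-8")
    backup = backup_profile(demo)
    original = backup.read_text(encoding="utf-8")

print(original)
```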

## Notes

- Every review depends on the calibration table. If it's wrong, every review is wrong. Re-run setup when your risk posture changes (new regulator, new consent decree, new GC).
- `is-this-a-problem` is designed for PMs to self-serve. It answers fast and routes the question to a full review when a quick answer isn't enough.
- Feature risk assessment is for the 10% of launches that need depth. Most don't, so don't generate paperwork for them.
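
The notes above imply three levels of depth: a quick answer, a launch review, and a feature risk assessment. One possible reading of that routing is sketched here. The skill names come from this README; the `route` helper, the outcome labels, and the `escalated` flag are hypothetical.

```python
def route(category, calibration, escalated=False):
    """Hypothetical helper: choose how deep a question needs to go."""
    if escalated:
        # Escalated items get a feature risk assessment.
        return "feature-risk-assessment"
    if calibration.get(category) == "wave_through":
        # The table says this category normally passes: answer on the spot.
        return "quick answer"
    # Blocking or unknown categories go to a full review.
    return "launch-review"


# Hypothetical calibration table.
calibration = {"data collection": "block", "pricing test": "wave_through"}

print(route("pricing test", calibration))                     # quick answer
print(route("data collection", calibration))                  # launch-review
print(route("data collection", calibration, escalated=True))  # feature-risk-assessment
```

In this sketch a single wrong row in the table changes the route for every question in that category, which is why the table deserves the most care.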

## Prerequisites

Some features reference external integrations (document management, launch trackers, eDiscovery, case management, regulatory feeds). These are not bundled — if you have an MCP server for one of these in your environment, the relevant features will use it. Without one, the plugin falls back to file upload and manual workflows. Run `/product-legal:cold-start-interview --check-integrations` to see what's available in your environment.
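
A minimal sketch of that fallback, assuming it is decided separately for each integration. The integration names are the ones listed above; the `input_plan` helper and its labels are hypothetical and do not reflect the output of `--check-integrations`.

```python
INTEGRATIONS = [
    "document management",
    "launch trackers",
    "eDiscovery",
    "case management",
    "regulatory feeds",
]


def input_plan(available):
    """Hypothetical helper: map each integration to how its data would arrive."""
    # Assumption: the fallback applies per integration, not all-or-nothing.
    return {
        name: "MCP server" if name in available else "file upload / manual"
        for name in INTEGRATIONS
    }


# Hypothetical environment with only a launch tracker available.
plan = input_plan({"launch trackers"})
print(plan["launch trackers"])  # MCP server
print(plan["eDiscovery"])       # file upload / manual
```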

## Configuration

Your configuration is stored at `~/.claude/plugins/config/claude-for-legal/product-legal/CLAUDE.md` and survives plugin updates, so you don't need to re-run setup after an update.
